# Datadog REST API — Endpoint Reference

All requests go to `${DD_API}` (e.g. `https://api.datadoghq.com`) with these headers:

```
DD-API-KEY: ${DD_API_KEY}
DD-APPLICATION-KEY: ${DD_APP_KEY}      # required for nearly all endpoints below
Content-Type: application/json          # on any request with a body
```

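If your org is not on US1, replace `datadoghq.com` in the host with your site (`us3.datadoghq.com`,
`us5.datadoghq.com`, `datadoghq.eu`, `ap1.datadoghq.com`, `ap2.datadoghq.com`, `ddog-gov.com`), e.g.
`https://api.us3.datadoghq.com`. The official docs live at `https://docs.datadoghq.com/api/latest/`.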

Many query params below are bracketed (`page[size]`, `filter[query]`, …). `curl` parses `[` and `]`
as URL glob syntax unless you pass `-g` or percent-encode them; the `ddog` helper already passes
`-g`. See `../SKILL.md` → Request setup for the `curl -g` / percent-encoding requirement.
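
Outside `curl`, percent-encoding the brackets has the same effect. A minimal sketch that builds (but
does not send) a request with the headers above, assuming `DD_API`, `DD_API_KEY` and `DD_APP_KEY`
are set in the environment; `build_request` is a hypothetical helper name.

```python
import json
import os
import urllib.parse
import urllib.request


def build_request(method, path, params=None, body=None):
    """Hypothetical helper: return an authenticated, unsent request."""
    url = os.environ["DD_API"] + path
    if params:
        # urlencode escapes "[" and "]" as %5B and %5D.
        url += "?" + urllib.parse.urlencode(params)
    headers = {
        "DD-API-KEY": os.environ["DD_API_KEY"],
        "DD-APPLICATION-KEY": os.environ["DD_APP_KEY"],
    }
    data = None
    if body is not None:
        # Content-Type is only needed when a body is sent.
        headers["Content-Type"] = "application/json"
        data = json.dumps(body).encode("utf-8")
    return urllib.request.Request(url, data=data, headers=headers, method=method)
```

Pass the result to `urllib.request.urlopen` to send it.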

## Table of contents

- [Validation & org](#validation--org)
- [Metrics](#metrics)
- [Logs](#logs)
- [Monitors](#monitors)
- [Downtime](#downtime)
- [Dashboards](#dashboards)
- [SLOs](#slos)
- [Events](#events)
- [APM / Traces](#apm--traces)
- [Incidents](#incidents)
- [Notebooks](#notebooks)
- [Hosts & Tags](#hosts--tags)
- [Users & Teams](#users--teams)
- [RUM](#rum)
- [Cross-cutting notes](#cross-cutting-notes)

---

## Validation & org

- **`GET /api/v1/validate`** — Validate `DD-API-KEY`. Returns `{"valid": true}`. App key not required.
- **`GET /api/v1/org`** — Your org's settings and ID.
- **`GET /api/v2/api_keys`** — List API keys (requires admin app key).

## Metrics

- **`GET /api/v1/query`** — Time-series query. Params: `from` (unix s), `to` (unix s), `query` (metric syntax).
- **`GET /api/v1/metrics`** — List actively-reporting metric names. Param: `from` (unix s).
- **`GET /api/v1/search`** — **Deprecated**, use `/api/v2/metrics` instead. Search metrics. Param: `q=metrics:<prefix>`.
- **`GET /api/v2/metrics`** — List tag-configured / queryable metrics. Params: `filter[configured]`, `filter[tags_configured]`, `filter[queried]`, `window[seconds]`. Bracketed params need `curl -g`.
- **`GET /api/v2/metrics/{name}/tags`** — Tags configured on a metric.
- **`GET /api/v2/metrics/{name}/all-tags`** — All tag keys/values actively reporting.
- **`POST /api/v1/series`** — **Submit** custom metrics. Body: `{"series":[{"metric":"x","points":[[ts,val]],"type":"gauge","tags":[...]}]}`. Only `DD-API-KEY` needed.
- **`POST /api/v2/query/timeseries`** — Newer query interface, accepts multiple queries and formulas in one call. Body: `{"data":{"type":"timeseries_request","attributes":{"from":<ms>,"to":<ms>,"queries":[{"data_source":"metrics","name":"a","query":"avg:..."}],"formulas":[{"formula":"a"}]}}}`. Each query needs a `name` that the `formulas[]` array references; pass `{"formula":"<name>"}` for a passthrough.

Metric query syntax:
`space_agg:metric.name{tag:val, tag2:val2} by {group}.rollup(method, interval)`, with `interval` in
seconds. Space aggregators: `avg`, `sum`, `min`, `max`, and `count` (distribution metrics).
Arithmetic (`a / b * 100`) and functions (`rate()`, `diff()`, `ewma_10()`) work as they do in the UI.
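
A sketch that assembles that syntax and feeds two named queries into one
`/api/v2/query/timeseries` formula. Both helper names and the `app.*` metric names are
hypothetical; `{*}` is used as the "no tag filter" scope.

```python
def metric_query(agg, metric, tags=(), group=None, rollup=None):
    """Hypothetical helper: format space_agg:metric{tags} by {group}.rollup(...)."""
    scope = ",".join(tags) or "*"
    query = f"{agg}:{metric}{{{scope}}}"
    if group:
        query += f" by {{{group}}}"
    if rollup:
        method, interval_s = rollup
        query += f".rollup({method}, {interval_s})"
    return query


def percent_body(from_ms, to_ms, numerator, denominator):
    """Hypothetical helper: v2 timeseries body computing a / b * 100."""
    return {"data": {"type": "timeseries_request", "attributes": {
        "from": from_ms,  # milliseconds, not seconds
        "to": to_ms,
        "queries": [
            {"data_source": "metrics", "name": "a", "query": numerator},
            {"data_source": "metrics", "name": "b", "query": denominator},
        ],
        # The formula refers to the queries by their "name".
        "formulas": [{"formula": "a / b * 100"}],
    }}}


# Metric names below are placeholders.
errors = metric_query("sum", "app.errors", ["env:prod"], "host", ("sum", 60))
total = metric_query("sum", "app.requests", ["env:prod"], "host", ("sum", 60))
body = percent_body(1704067200000, 1704070800000, errors, total)
```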

## Logs

Search, aggregation, and ingest are v2 `POST` endpoints with a JSON body. Search also has a `GET`
variant, and index configuration is a v1 `GET`.

- **`POST /api/v2/logs/events/search`** — Search raw logs. Body: `{"filter":{"query","from","to","indexes":["main"]},"sort":"-timestamp","page":{"limit":50,"cursor":"..."}}`.
- **`GET /api/v2/logs/events`** — Same search via query params: `filter[query]`, `filter[from]`, `filter[to]`, `sort`, `page[cursor]`, `page[limit]`.
- **`POST /api/v2/logs/analytics/aggregate`** — Bucket logs by facet. Body: `{"filter":{...},"compute":[{"aggregation":"count"}|{"aggregation":"avg","metric":"@duration"}],"group_by":[{"facet":"service","limit":10,"sort":{"aggregation":"count","order":"desc"}}]}`.
- **`GET /api/v1/logs/config/indexes`** — List log indexes and their retention/filters.
- **`POST /api/v2/logs`** — **Ingest** logs. Uses `http-intake.logs.${DD_SITE}` host, not `api.`.

Query syntax: `service:web status:error @http.status_code:>=500 "exact phrase" -excluded`. An `@`
prefix targets a log attribute; no prefix targets a reserved attribute (`service`, `status`, `host`,
`source`) or a tag.

Aggregation functions: `count`, `cardinality`, `avg`, `sum`, `min`, `max`, `median`,
`pc75`/`pc90`/`pc95`/`pc98`/`pc99`.
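
Search results are paged by cursor. A minimal loop, assuming the response carries logs in `data` and
the next cursor in `meta.page.after`, and that `post(path, body)` is a hypothetical callable you
supply that returns the parsed JSON.

```python
def iter_logs(post, query, start="now-15m", end="now", limit=50):
    """Yield every log matching `query`, following the cursor until it runs out."""
    body = {
        "filter": {"query": query, "from": start, "to": end},
        "sort": "-timestamp",
        "page": {"limit": limit},  # no cursor on the first request
    }
    while True:
        page = post("/api/v2/logs/events/search", body)
        yield from page.get("data", [])
        # Assumption: the next cursor is at meta.page.after and is absent on the last page.
        cursor = page.get("meta", {}).get("page", {}).get("after")
        if not cursor:
            return
        body["page"]["cursor"] = cursor
```

Because it is a generator, breaking out of the caller's loop stops further requests.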

## Monitors

- **`GET /api/v1/monitor`** — List all monitors. Params: `monitor_tags`, `tags`, `name`, `group_states` (`all`/`alert`/`warn`/`no data`), `with_downtimes`, `page`, `page_size`.
- **`GET /api/v1/monitor/{id}`** — One monitor. Param: `group_states`.
- **`GET /api/v1/monitor/search`** — Faceted search. Params: `query` (e.g. `status:alert team:foo`), `page`, `per_page`, `sort` (e.g. `status,asc`). Returns `monitors[]` + `metadata`.
- **`GET /api/v1/monitor/groups/search`** — Same, but per alert group.
- **`POST /api/v1/monitor`** — Create. Body: `{"type":"metric alert","query":"avg(last_5m):...> 0.8","name":"...","message":"@slack-oncall","options":{"thresholds":{"critical":0.8,"warning":0.6},"notify_no_data":false,"renotify_interval":0}}`.
- **`PUT /api/v1/monitor/{id}`** — Update. Send partial body — only the fields you change.
- **`DELETE /api/v1/monitor/{id}`** — Delete. Check `/api/v1/monitor/can_delete?monitor_ids=1,2` first if the monitor might be referenced by SLOs or composites.
- **`POST /api/v1/monitor/{id}/mute`** — **Legacy, removed from the API reference.** Still responds. Body: `{"scope":"host:foo","end":<unix_s>}`. Prefer a v2 downtime with `monitor_identifier.monitor_id`.
- **`POST /api/v1/monitor/{id}/unmute`** — **Legacy, removed from the API reference.** Still responds. Body: `{"scope":"...","all_scopes":false}`. Prefer cancelling the v2 downtime.
- **`POST /api/v1/monitor/validate`** — Validate a monitor body without creating it. Same body as create.

Monitor `type` values: `metric alert`, `query alert`, `service check`, `log alert`,
`trace-analytics alert`, `slo alert`, `event-v2 alert`, `composite`, `process alert`, `rum alert`,
`ci-pipelines alert`, `audit alert`, `database-monitoring alert`.

`overall_state` values: `OK`, `Alert`, `Warn`, `No Data`, `Skipped`, `Unknown`, `Ignored`.
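
Since validate and create share a body, one option is to validate first. This sketch derives the
query's threshold and `thresholds.critical` from one value so they cannot drift apart. The helper
names are hypothetical, and `post(path, body)` is assumed to raise on a non-2xx response.

```python
def metric_monitor(name, metric_query, critical, warning, message):
    """Hypothetical helper: body for an above-threshold metric alert."""
    return {
        "type": "metric alert",
        # The same value appears in the query and in thresholds.critical.
        "query": f"avg(last_5m):{metric_query} > {critical}",
        "name": name,
        "message": message,
        "options": {
            "thresholds": {"critical": critical, "warning": warning},
            "notify_no_data": False,
            "renotify_interval": 0,
        },
    }


def create_validated(post, body):
    """Validate, then create. Assumes `post` raises on error, skipping the create."""
    post("/api/v1/monitor/validate", body)
    return post("/api/v1/monitor", body)
```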

## Downtime

Scheduled downtime suppresses monitor notifications. The v1 `/api/v1/downtime` endpoints are
deprecated; use v2. Creating a v2 downtime is also the documented way to mute a single monitor: set
`monitor_identifier` to `{"monitor_id": <id>}`.

- **`GET /api/v2/downtime`** — List. Params: `current_only`, `include=created_by,monitor`.
- **`POST /api/v2/downtime`** — Create. Body: `{"data":{"type":"downtime","attributes":{"scope":"env:prod","schedule":{"start":"...","end":"..."},"monitor_identifier":{"monitor_tags":["*"]}}}}`. `scope` and `monitor_identifier` are required; `monitor_identifier` is `{"monitor_id":<id>}` or `{"monitor_tags":[...]}`. Schedule timestamps are ISO-8601 with a zero UTC offset.
- **`GET/PATCH/DELETE /api/v2/downtime/{id}`** — Fetch / update / cancel. DELETE returns `204 No Content` — add `-w '\n%{http_code}\n'` to see success.
- **`GET /api/v2/monitor/{monitor_id}/downtime_matches`** — Active downtimes affecting a monitor.
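
A sketch of the create body for muting one monitor, showing the zero-offset timestamp rule.
`mute_monitor_body` is a hypothetical helper, and `start` is assumed to be timezone-aware.

```python
from datetime import timedelta, timezone


def mute_monitor_body(monitor_id, scope, start, minutes):
    """Hypothetical helper: v2 downtime body for a single monitor."""
    # Convert to UTC so isoformat() ends in +00:00 (assumes `start` is timezone-aware).
    start_utc = start.astimezone(timezone.utc)
    end_utc = start_utc + timedelta(minutes=minutes)
    return {"data": {"type": "downtime", "attributes": {
        "scope": scope,
        "monitor_identifier": {"monitor_id": monitor_id},
        "schedule": {
            "start": start_utc.isoformat(timespec="seconds"),
            "end": end_utc.isoformat(timespec="seconds"),
        },
    }}}
```

Keep the downtime ID from the response; cancelling it with `DELETE` is the unmute.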

## Dashboards

- **`GET /api/v1/dashboard`** — List, returns lightweight summaries under `dashboards[]`.
- **`GET /api/v1/dashboard/{id}`** — Full dashboard JSON including `widgets[]` with their queries.
- **`POST /api/v1/dashboard`** — Create. Body: `{"title","layout_type":"ordered"|"free","widgets":[...]}`.
- **`PUT /api/v1/dashboard/{id}`** — **Full replace.** GET → mutate → PUT the whole doc.
- **`DELETE /api/v1/dashboard/{id}`** — Delete.
- **`GET /api/v1/dashboard/lists/manual`** — Dashboard lists.
- **`GET /api/v1/dashboard/public/{token}`** — Shared (public) dashboard by token.

Dashboard IDs are short alpha strings (`abc-def-ghi`), visible in the URL, not the title.
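
The GET → mutate → PUT cycle can be sketched as follows. `call(method, path, body)` is a
hypothetical callable returning parsed JSON, and the sketch assumes the `GET` response is accepted
back by `PUT` unchanged.

```python
def rename_dashboard(call, dashboard_id, new_title):
    """Hypothetical helper: change one field without dropping the others."""
    path = f"/api/v1/dashboard/{dashboard_id}"
    doc = call("GET", path, None)
    doc["title"] = new_title
    # PUT replaces everything, so widgets and layout_type are sent back too.
    # Assumption: the GET payload round-trips through PUT as-is.
    return call("PUT", path, doc)
```

An edit made in the UI between the `GET` and the `PUT` would be overwritten.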

## SLOs

- **`GET /api/v1/slo`** — List. Params: `ids`, `query`, `tags_query`, `metrics_query`, `limit`, `offset`.
- **`GET /api/v1/slo/{id}`** — One SLO. Param: `with_configured_alert_ids`.
- **`GET /api/v1/slo/{id}/history`** — Uptime over a window. Params: `from_ts`, `to_ts` (unix s), `target`, `apply_correction`.
- **`POST /api/v1/slo`** — Create.
- **`PUT/DELETE /api/v1/slo/{id}`** — Update / delete.
- **`GET /api/v1/slo/{id}/corrections`** — Status corrections.
- **`GET /api/v1/slo/search`** — Faceted search. Params: `query`, `page[size]`, `page[number]`.

SLO `type` is `metric`, `monitor`, or `time_slice`. Thresholds:
`[{"timeframe":"30d","target":99.9,"warning":99.95}]`.
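
To query history over the same window as a threshold, convert its `timeframe` to `from_ts`/`to_ts`.
A minimal sketch, assuming day-based timeframes such as `30d`; `slo_history_path` is a hypothetical
helper.

```python
import urllib.parse


def slo_history_path(slo_id, threshold, now_s):
    """Hypothetical helper: history path covering one threshold's timeframe."""
    timeframe = threshold["timeframe"]
    if not timeframe.endswith("d"):
        # Assumption: only "<n>d" timeframes are handled here.
        raise ValueError(f"unsupported timeframe: {timeframe}")
    window_s = int(timeframe[:-1]) * 86400
    params = {
        "from_ts": now_s - window_s,  # unix seconds
        "to_ts": now_s,
        "target": threshold["target"],
    }
    return f"/api/v1/slo/{slo_id}/history?" + urllib.parse.urlencode(params)
```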

## Events

- **`GET /api/v1/events`** — Query stream. Params: `start`, `end` (unix s), `priority`, `sources`, `tags`, `unaggregated`.
- **`GET /api/v1/events/{id}`** — One event.
- **`POST /api/v1/events`** — Post an event. Body: `{"title","text","tags":[],"alert_type":"info"|"warning"|"error"|"success","priority":"normal"|"low","aggregation_key","source_type_name","date_happened":<unix_s>}`. Only `DD-API-KEY` required.
- **`POST /api/v2/events/search`** — Search. Body: `{"filter":{"query","from","to"},"sort":"-timestamp","page":{"limit","cursor"}}`.
- **`GET /api/v2/events`** — Same search via `filter[query]` etc. query params.
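
A sketch of a `POST /api/v1/events` body for a deploy marker, checking `alert_type` against the
values listed above. The helper name and the `deploy-<service>` key format are hypothetical.

```python
ALERT_TYPES = {"info", "warning", "error", "success"}


def deploy_event(service, version, happened_s, alert_type="info"):
    """Hypothetical helper: v1 event body for a deployment."""
    if alert_type not in ALERT_TYPES:
        raise ValueError(f"unknown alert_type: {alert_type}")
    return {
        "title": f"Deployed {service} {version}",
        "text": f"{service} is now running {version}",
        "tags": [f"service:{service}"],
        "alert_type": alert_type,
        "priority": "normal",
        # Hypothetical key format: one shared key per service.
        "aggregation_key": f"deploy-{service}",
        "date_happened": happened_s,  # unix seconds
    }
```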

## APM / Traces

- **`POST /api/v2/spans/events/search`** — Search spans. Body wrapped in JSON:API envelope: `{"data":{"type":"search_request","attributes":{"filter":{"query","from","to"},"sort","page":{"limit","cursor"}}}}`.
- **`GET /api/v2/spans/events`** — Same via `filter[query]` etc. query params.
- **`POST /api/v2/spans/analytics/aggregate`** — Aggregate spans. Same envelope; `attributes.compute`, `attributes.group_by` like log aggregation.
- **`GET/POST /api/v2/services/definitions`** — Service Catalog definitions (owner, team, links, contacts). Param: `schema_version`.

Span query syntax mirrors logs: `service:web resource_name:"GET /users" @http.status_code:>=500`. To
reconstruct a trace, search with `trace_id:<id>` and sort by `timestamp`.
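
A minimal sketch of that search body. `trace_search_body` is a hypothetical helper, and the default
window and limit are arbitrary choices.

```python
def trace_search_body(trace_id, start="now-1h", end="now", limit=100, cursor=None):
    """Hypothetical helper: span search body for one trace, oldest span first."""
    page = {"limit": limit}
    if cursor:
        page["cursor"] = cursor  # only sent on follow-up pages
    return {"data": {"type": "search_request", "attributes": {
        "filter": {"query": f"trace_id:{trace_id}", "from": start, "to": end},
        "sort": "timestamp",  # ascending; "-timestamp" would be newest first
        "page": page,
    }}}
```

The window has to cover the whole trace, or spans outside it are left out of the result.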

## Incidents

Unstable/beta endpoints — shapes may shift.

- **`GET /api/v2/incidents`** — List. Params: `page[size]`, `page[offset]`, `include=users`.
- **`GET /api/v2/incidents/{id}`** — One incident.
- **`POST /api/v2/incidents`** — Create. Body: `{"data":{"type":"incidents","attributes":{"title","customer_impacted":false,"fields":{"severity":{"type":"dropdown","value":"SEV-3"}}}}}`.
- **`PATCH /api/v2/incidents/{id}`** — Update fields / state transitions.
- **`GET/PATCH /api/v2/incidents/{id}/attachments`** — Postmortem links etc.
- **`GET /api/v2/incidents/{id}/relationships/todos`** — Incident todo items.
- **`GET /api/v2/incidents/search`** — Param: `query` (e.g. `state:active severity:SEV-1`).

## Notebooks

- **`GET /api/v1/notebooks`** — List. Params: `author_handle`, `query`, `is_template`, `type`, `count`, `start`.
- **`GET /api/v1/notebooks/{id}`** — One notebook with all cells.
- **`POST /api/v1/notebooks`** — Create. Body: `{"data":{"type":"notebooks","attributes":{"name","cells":[...],"time":{"live_span":"1h"}}}}`.
- **`PUT /api/v1/notebooks/{id}`** — **Full replace**, same caveat as dashboards.
- **`DELETE /api/v1/notebooks/{id}`** — Delete.

## Hosts & Tags

- **`GET /api/v1/hosts`** — List hosts. Params: `filter`, `sort_field`, `sort_dir`, `start`, `count`, `from`, `include_muted_hosts_data`.
- **`GET /api/v1/hosts/totals`** — Active / up counts.
- **`POST /api/v1/host/{name}/mute`** — Mute a host. Body: `{"end":<unix_s>,"message":"..."}`.
- **`POST /api/v1/host/{name}/unmute`** — Unmute.
- **`GET /api/v1/tags/hosts`** — All tags by host.
- **`GET/POST/PUT/DELETE /api/v1/tags/hosts/{host}`** — Tags for one host.

## Users & Teams

- **`GET /api/v2/users`** — List. Params: `page[size]`, `page[number]`, `sort`, `filter`, `filter[status]`.
- **`GET /api/v2/users/{id}`** — One user.
- **`GET /api/v2/current_user`** — Who the app key belongs to.
- **`GET /api/v2/team`** — List teams.
- **`GET /api/v2/team/{id}/memberships`** — Team membership.
- **`GET /api/v2/roles`** — RBAC roles.
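
The users list pages by number rather than by cursor. A sketch, assuming `page[number]` starts at 0
and that a short page marks the end; `get(path, params)` is a hypothetical callable returning parsed
JSON.

```python
def iter_users(get, page_size=100):
    """Yield users page by page until a page comes back short."""
    number = 0  # assumption: pages are zero-indexed
    while True:
        params = {"page[size]": page_size, "page[number]": number}
        users = get("/api/v2/users", params).get("data", [])
        yield from users
        # Assumption: fewer than page_size results means this was the last page.
        if len(users) < page_size:
            return
        number += 1
```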

## RUM

- **`POST /api/v2/rum/events/search`** — Search RUM events (sessions/views/actions/errors/resources). Body: `{"filter":{"query","from","to"},"sort","page"}`.
- **`POST /api/v2/rum/analytics/aggregate`** — Aggregate RUM events. Same shape as log aggregation.
- **`GET /api/v2/rum/applications`** — List RUM applications.
- **`GET/POST /api/v2/rum/config/metrics`** — Custom RUM-based metrics.

Query: `@type:error @application.id:<id> @error.source:source`.
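
A sketch of an aggregate body that counts errors per facet for one application. The helper name is
hypothetical.

```python
def rum_error_counts_body(app_id, facet="@error.source", start="now-1h", end="now", limit=10):
    """Hypothetical helper: flat (no envelope) RUM aggregate body."""
    return {
        "filter": {
            "query": f"@type:error @application.id:{app_id}",
            "from": start,
            "to": end,
        },
        "compute": [{"aggregation": "count"}],
        "group_by": [{
            "facet": facet,
            "limit": limit,
            "sort": {"aggregation": "count", "order": "desc"},
        }],
    }
```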

---

## Cross-cutting notes

**JSON:API envelope.** v2 collection endpoints (incidents, users, downtime, spans) and the v1
notebooks endpoints wrap payloads as `{"data": {"type": "...", "attributes": {...}}}`, or
`{"data": [...]}` on lists. Request bodies for v2 logs, events, and RUM search use a flat
`{"filter": ..., "page": ...}` shape. When you get a `400`, check whether you omitted a required
envelope or added one the endpoint does not expect.
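
A small sketch of the difference: the same search fields go flat to logs and wrapped to spans.
`envelope` is a hypothetical helper and the field values are placeholders.

```python
def envelope(resource_type, attributes):
    """Hypothetical helper: wrap attributes in the JSON:API envelope."""
    return {"data": {"type": resource_type, "attributes": attributes}}


search = {
    "filter": {"query": "service:web", "from": "now-1h", "to": "now"},
    "page": {"limit": 50},
}
logs_body = search                               # flat: /api/v2/logs/events/search
spans_body = envelope("search_request", search)  # wrapped: /api/v2/spans/events/search
incident_body = envelope("incidents", {          # wrapped: /api/v2/incidents
    "title": "Placeholder title",
    "customer_impacted": False,
    "fields": {"severity": {"type": "dropdown", "value": "SEV-3"}},
})
```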

**Timestamps.** v1 endpoints generally want Unix **seconds**. v2 filter objects accept
`now`/`now-1h`, ISO-8601, or Unix **milliseconds**. The `/api/v2/query/timeseries` body wants
milliseconds. Mixing these up is the most common silent-wrong-result bug.
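
One way to avoid the mix-up is to derive all three forms from a single timezone-aware value. A
minimal sketch; `timestamps` and its key names are hypothetical.

```python
from datetime import datetime, timezone


def timestamps(moment):
    """Hypothetical helper: one instant in each format the API uses."""
    if moment.tzinfo is None:
        # A naive datetime would be read as local time and shift the window.
        raise ValueError("moment must be timezone-aware")
    seconds = moment.timestamp()
    return {
        "unix_s": int(seconds),            # v1 params
        "unix_ms": round(seconds * 1000),  # v2 filters, /api/v2/query/timeseries
        "iso": moment.astimezone(timezone.utc).isoformat(),  # v2 filters
    }


new_year = timestamps(datetime(2024, 1, 1, tzinfo=timezone.utc))
```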

**Idempotency.** None of the write endpoints are idempotent. Posting an event or creating a monitor
twice creates two. Check for existence first if a retry is possible.
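
A check-then-create sketch for monitors, assuming names are unique in your org. `get(path, params)`
and `post(path, body)` are hypothetical callables returning parsed JSON.

```python
def ensure_monitor(get, post, body):
    """Hypothetical helper: return the monitor with this name, creating it if absent."""
    candidates = get("/api/v1/monitor", {"name": body["name"]})
    for monitor in candidates:
        if monitor["name"] == body["name"]:
            return monitor
    return post("/api/v1/monitor", body)
```

This covers sequential retries only; two concurrent callers can both pass the check and create
duplicates.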

**Permissions.** App keys inherit the creating user's role. Common `403` causes: a read-only user
trying to mutate, an org-scoped key in the wrong org, or a key lacking the `logs_read_data` /
`monitors_write` / `incidents_read` RBAC permission.
